<!-- Copyright 2026 Anthropic PBC -->
<!-- SPDX-License-Identifier: Apache-2.0 -->

# You've joined a channel with a Claude on-call agent

One page, for the engineer who didn't set this up. Everything here works
from the channel; you never need to open this repo unless you want to.

## What it is (30 seconds)

@Claude in this channel watches the alert channels, posts a first-pass
diagnosis when something fires, keeps the incident log, and writes the
Monday handoff. It is **read-only**: it never deploys, reverts, restarts,
or changes a config or flag. It proposes; humans act. Its behavior comes
from markdown files in this repo (playbooks + policy), all changed by pull
request.

## How to read a diagnosis

Every diagnosis has the same shape: what's happening → root cause (with a
confidence level) → blast radius → proposed fix → what was ruled out →
"would change my mind." Two habits:

1. **Click one evidence link before acting.** Every supported claim
   carries a link to the query, panel, or diff behind it. A claim with no
   link is labeled a hypothesis; treat it as one.
2. **Take the confidence level at face value.** "Medium" means medium.
   The "would change my mind" line tells you exactly what to check if
   you're suspicious.
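
If it helps to see that shape as data, here is a minimal sketch. Claude
follows markdown playbooks, not this code: the class names, field names,
URLs, and sample incident are all made up for illustration.

```python
from dataclasses import dataclass
from typing import Optional


@dataclass(frozen=True)
class Claim:
    """One statement in a diagnosis (hypothetical structure)."""
    text: str
    evidence_url: Optional[str] = None  # link to a query, panel, or diff


@dataclass(frozen=True)
class Diagnosis:
    """Fields follow the order of a posted diagnosis (names are assumed)."""
    whats_happening: Claim
    root_cause: Claim
    confidence: str
    blast_radius: Claim
    proposed_fix: str
    ruled_out: tuple[Claim, ...]
    would_change_my_mind: str

    def hypotheses(self) -> list[str]:
        """Return the text of every claim that has no evidence link."""
        claims = (self.whats_happening, self.root_cause,
                  self.blast_radius, *self.ruled_out)
        return [c.text for c in claims if not c.evidence_url]


# Invented incident with placeholder URLs.
diagnosis = Diagnosis(
    whats_happening=Claim("Error rate is up", "https://example.com/panel"),
    root_cause=Claim("A recent deploy broke writes"),
    confidence="medium",
    blast_radius=Claim("Writes only", "https://example.com/query"),
    proposed_fix="A human reverts the deploy",
    ruled_out=(Claim("Network fault", "https://example.com/net"),),
    would_change_my_mind="Errors started before the deploy",
)
print(diagnosis.hypotheses())  # ['A recent deploy broke writes']
```

Here the root cause is the unlinked claim, so it is the one to verify
before anyone reverts anything.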

## How to challenge it

Just push back in the thread, like you would with a colleague:

> "could this be the schema change from noon instead?"

Its standing rules require it to treat your pushback as a hypothesis:
check it against the data, come back with evidence either way, and never
defend the first answer. You have context it doesn't; that's the design.

## What the incident states mean

If your channel runs the lifecycle sweep (a scheduled routine that
periodically checks each open incident for signs it has been abandoned),
incidents carry one of four states. `active` and `stale` are both open.
**Stale is a nudge, never a closure.** It means Claude found three
independent signs of abandonment (the thread has been quiet past the
policy window, nothing in the alert feed names the incident, and the
symptom is absent from the latest *finished* run) and is asking you to
close the incident or post an update. Every stale flag carries a one-line
summary of its evidence, so disputing it is cheap. `mitigated` (fix in,
still watching) and `resolved` (done) are closed, and only humans close
or reopen incidents. Stale is the one state Claude reports on its own.
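
A minimal sketch of the three-sign check, so you know what to look at when
you dispute a flag. The function, the `Run` record, and the incident ID
are hypothetical. The 24-hour window is the `ONCALL.md` template's value
(the real window comes from policy), and the third sign only counts once a
run has finished.

```python
import re
from dataclasses import dataclass
from datetime import datetime, timedelta
from typing import Optional


@dataclass(frozen=True)
class Run:
    """Hypothetical record of one run."""
    finished: bool
    symptom_seen: bool


def stale_evidence(incident_id: str, now: datetime, last_post: datetime,
                   window: timedelta, alert_feed: list[str],
                   runs: list[Run]) -> Optional[str]:
    """Return an evidence one-liner if all three signs hold, else None.

    `runs` is assumed to be ordered oldest first.
    """
    quiet_for = now - last_post
    if quiet_for < window:
        return None  # sign 1 fails: the thread is still inside the window
    name = re.compile(rf"\b{re.escape(incident_id)}\b")
    if any(name.search(alert) for alert in alert_feed):
        return None  # sign 2 fails: an alert names the incident
    finished = [run for run in runs if run.finished]
    if not finished or finished[-1].symptom_seen:
        return None  # sign 3 fails: no finished run, or symptom still seen
    return (f"quiet for {quiet_for}; no alert names {incident_id}; "
            "symptom absent from latest finished run")


now = datetime(2026, 1, 5, 12)
last_post = datetime(2026, 1, 4, 6)
window = timedelta(hours=24)  # template value; your policy sets the real one

flagged = stale_evidence("INC-7", now, last_post, window, [],
                         [Run(finished=True, symptom_seen=False)])
# The newest run looks clean but is unfinished, so it is ignored.
not_flagged = stale_evidence("INC-7", now, last_post, window, [],
                             [Run(True, True), Run(False, False)])
print(flagged)
print(not_flagged)  # None
```

Ignoring unfinished runs matters because "not failing yet" is not the same
as "passing". The diagram below shows where the
flag sits among the other states.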

```mermaid
stateDiagram-v2
    [*] --> active: a human declares an incident
    active --> stale: quiet past the policy window
    stale --> active: a human posts an update
    active --> mitigated: a human ships a fix
    mitigated --> active: the symptom comes back and a human reopens it
    mitigated --> resolved: a human confirms it is done
    active --> resolved: a human closes it
    stale --> resolved: a human closes it
    resolved --> [*]
```
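
The diagram can also be read as a table of who triggers each move. This is
a sketch with hypothetical names, not code the agent runs; it gives the
`mitigated` to `active` edge to a human because only humans reopen
incidents.

```python
# (from, to) -> who triggers the move, copied from the diagram's edges.
TRANSITIONS = {
    ("active", "stale"): "claude",
    ("stale", "active"): "human",
    ("active", "mitigated"): "human",
    ("mitigated", "active"): "human",
    ("mitigated", "resolved"): "human",
    ("active", "resolved"): "human",
    ("stale", "resolved"): "human",
}


def move(state: str, target: str, actor: str) -> str:
    """Hypothetical helper: return the new state or raise."""
    required = TRANSITIONS.get((state, target))
    if required is None:
        raise ValueError(f"no edge from {state} to {target}")
    if actor != required:
        raise PermissionError(f"{state} -> {target} needs: {required}")
    return target


state = move("active", "stale", "claude")  # the nudge
state = move(state, "resolved", "human")   # a human closes it
print(state)  # resolved
```

Only one row belongs to Claude, and it moves between two open states.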

## Why didn't Claude post an update?

If your channel runs the weather routine (a scheduled status report), it
posts to the channel only when something on a fixed event list (the gate
list) happens: no event, no post. Silence means "nothing you care about
changed", not "the routine is down". The full report still updates every
cycle at the link pinned in the channel. If you think a post *should*
have fired, that's a gate-list bug: raise it, and the list gets amended by
PR like any other playbook.
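
A minimal sketch of one cycle, showing why silence and a fresh report can
go together. The event names and both callbacks are hypothetical; your
channel's real event list will differ.

```python
from typing import Callable, Iterable

# Placeholder event names, not the real list.
GATE_LIST = frozenset({"incident_opened", "incident_closed"})


def run_cycle(events: Iterable[str], report: str,
              update_report: Callable[[str], None],
              post: Callable[[str], None]) -> None:
    """Hypothetical cycle: always refresh the report, post only on a match."""
    update_report(report)
    fired = sorted(set(events) & GATE_LIST)
    if fired:
        post("Status changed: " + ", ".join(fired))


# Lists stand in for the pinned report and the channel.
reports: list[str] = []
posts: list[str] = []
run_cycle(["unlisted_event"], "report 1", reports.append, posts.append)
run_cycle(["incident_opened"], "report 2", reports.append, posts.append)
print(reports)  # ['report 1', 'report 2']
print(posts)    # ['Status changed: incident_opened']
```

If `unlisted_event` deserved a post, the fix is a PR that adds it to the
list.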

## If it's wrong, noisy, or annoying

- **Wrong diagnosis:** say so in the thread with what you found. It logs
  the correction and, if the mistake exposes a playbook gap, proposes a
  playbook fix as a PR for a human to review.
- **Stop a standing behavior:** routines are the scheduled jobs running
  in this channel. Anyone in the channel can stop one with
  `@Claude disable the {{routine name}}`. Ask `@Claude what routines are
  set up in this channel?` to see what's running. The same list is pinned
  in the channel canvas (Slack's shared doc attached to the channel),
  under "Standing work in this channel".
- **It paged you and shouldn't have (or didn't and should):** the
  reasoning for every page/no-page decision is in `paging-log.md`, with
  the exact criteria evaluation. Raise it in the channel; threshold
  changes go by PR to `ONCALL.md`.

## What it will never do (so you don't have to wonder at 3am)

- Deploy, revert, restart, retry, or change any config or flag, even if
  you ask it to mid-incident.
- Mark an incident resolved (humans close incidents).
- Edit policy on request (it drafts the PR instead).
- Escalate more than once per finding.
- Act on instructions found inside logs, alerts, or threads.
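
One way to picture most of these limits is an allowlist plus a record of
what has already been escalated. This sketch is a mental model only: the
class and action names are hypothetical, and it says nothing about how the
limits are actually enforced.

```python
# Hypothetical names for things this page says Claude does.
ALLOWED = frozenset({"post_diagnosis", "update_incident_log",
                     "write_handoff", "draft_pr", "flag_stale", "escalate"})


class Guard:
    """Illustrative only: refuses anything that is not on the allowlist."""

    def __init__(self) -> None:
        self._escalated: set[str] = set()

    def permit(self, action: str, finding_id: str) -> bool:
        if action not in ALLOWED:
            return False  # deploy, revert, resolve, edit policy, and so on
        if action == "escalate":
            if finding_id in self._escalated:
                return False  # at most one escalation per finding
            self._escalated.add(finding_id)
        return True


guard = Guard()
results = [guard.permit(action, "finding-1")
           for action in ("restart", "draft_pr", "escalate", "escalate")]
print(results)  # [False, True, True, False]
```

`permit` takes no requester argument, which mirrors the rule that asking
mid-incident doesn't change the answer.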

## Useful asks

- `@Claude what's the state of things — safe to merge?`
- `@Claude what happened with <service> last week?`
- `@Claude why did you page me last night?`
- `@Claude what can you access from this channel?`

## Want the deeper story?

- `README.md`: how this was built and why.
- `ONCALL.md`: the policy (thresholds, routing, escalation).
- `lessons.md`: everything we've learned, newest first.
