<!-- Copyright 2026 Anthropic PBC -->
<!-- SPDX-License-Identifier: Apache-2.0 -->

# Getting Claude Tag ready for this kit

Claude Tag is @Claude living in your Slack channels. It's new, so this
page spells out what *you* can do yourself, what only your **Claude org
Owner** can do, and what to send them.
Finish the steps on this page before setup Phase 4 (the kit's Phase 0 will
remind you).

## What you need to know in one paragraph

Claude Tag is available on Claude Team and Enterprise plans. It starts
with **no access to anything**: an Owner provisions an identity for it with
its own service-account credentials (an "access bundle"), scoped to your
workspace or to specific channels. Channel work bills to an org usage
balance with a spend limit, not to your seat.
Full docs: [setup overview](https://claude.com/docs/claude-tag/admins/setup-overview) ·
[how it works](https://claude.com/docs/claude-tag/concepts/how-it-works) ·
[the identity model](https://claude.com/blog/agent-identity-access-model).

## What you can do yourself (no admin needed)

- `/invite @Claude` into your on-call channel and each alert channel you
  want watched (once the app is installed in the workspace).
- Check what it can reach: ask `@Claude what can you access from this channel?`
  or click **Configure** in the footer of any Claude reply.
- Create, list, edit, and disable routines in the channel (for example, ask
  "what routines are set up here?").
- Run this kit's Phases 0–3 from a local Claude Code session in the repo,
  before Tag is provisioned at all.

## What only an Owner can do

At [claude.ai/admin-settings/claude-tag](https://claude.ai/admin-settings/claude-tag)
(this requires the **Owner** role in the Claude org; an Admin can view the
setup but not complete it):

1. Pair the Slack workspace with the Claude organization.
2. Create Claude Tag's identity and access bundle.
3. Attach connections. This kit needs at minimum your **metrics source**,
   **log store**, and **code host** (with this repo included); your
   **pager** is optional. Start with read-only credentials everywhere; see
   [add connections](https://claude.com/docs/claude-tag/admins/add-connections)
   for the credential types each service accepts.
4. Scope the bundle to your on-call channel (and workspace, if desired).
5. Fund the usage balance and
   [set a spend limit](https://claude.com/docs/claude-tag/admins/set-spend-limit)
   for the pilot.
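
If you want to sanity-check what you plan to ask for before involving the
Owner, the requirements in steps 3 to 5 can be written down as a small
local check. This is a minimal sketch, not a Claude Tag config format: the
dict layout, the category labels, `plan_problems`, and the sample values are
all hypothetical.

```python
# Assumption: these labels and keys are hypothetical planning notes,
# not a schema that Claude Tag reads.
REQUIRED = ("metrics", "logs", "code_host")  # the pager is optional


def plan_problems(plan):
    """Return a list of ways the plan falls short of the kit's minimum."""
    connections = plan["connections"]  # maps category -> access level
    problems = [f"missing connection: {c}" for c in REQUIRED if c not in connections]
    # Every connection, including the optional pager, starts read-only.
    problems += [
        f"not read-only: {c}"
        for c, access in connections.items()
        if access != "read-only"
    ]
    if not plan["includes_repo"]:
        problems.append("repo not included")
    if not plan["channels"]:
        problems.append("no channel in scope")
    if plan["spend_limit"] is None:
        problems.append("no spend limit")
    return problems


# Hypothetical draft: no log store yet, pager too permissive, no limit set.
draft = {
    "connections": {"metrics": "read-only", "code_host": "read-only", "pager": "write"},
    "includes_repo": True,
    "channels": ["#example-oncall"],
    "spend_limit": None,
}
print(plan_problems(draft))
# ['missing connection: logs', 'not read-only: pager', 'no spend limit']
```

An empty list means the plan covers the kit's minimum and is ready to send.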

## The message to send your admin

Fill in the blanks, then send this to whoever owns your Claude org:

> Hi, our team is setting up a Claude-assisted on-call in
> **#{{on-call channel}}** using an open-source kit (repo:
> {{repo URL}}). Could you do the one-time Claude Tag provisioning for us?
>
> 1. At claude.ai/admin-settings/claude-tag (needs Owner role), pair our
>    Slack workspace if it isn't already.
> 2. Create or extend an access bundle scoped to **#{{on-call channel}}** with
>    **read-only** connections to: {{metrics tool}}, {{log tool}},
>    {{GitHub org/repo}}, and {{pager tool}} (read incidents only, no
>    paging permission yet).
> 3. Include our repo {{repo URL}} in the bundle so Claude can read its
>    playbooks.
> 4. Set a spend limit of {{amount}}. (No number yet? A few hundred
>    dollars is a common ceiling for a pilot month — the pilot itself
>    measures the real figure.)
>
> Nothing will act autonomously: the kit is propose-only, everything is
> read-only, and paging stays off until after a two-week shadow period
> (Claude only posts drafts to a review channel while humans run on-call
> as usual) that we review together. Setup guide: claude.com/docs/claude-tag/admins/setup-overview
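
Some blanks appear more than once (the channel name and the repo URL), so
it's easy to miss one by hand. A minimal sketch that fills the `{{…}}`
blanks and reports any left over; `fill_message`, the shortened template,
and the sample channel name are hypothetical and not part of the kit.

```python
import re

# Matches a blank such as {{on-call channel}} and captures the name inside.
PLACEHOLDER = re.compile(r"\{\{([^{}]+)\}\}")


def fill_message(template, values):
    """Fill known blanks; return the text and the names still unfilled."""
    # Unknown blanks are left untouched so they stay visible in the output.
    filled = PLACEHOLDER.sub(lambda m: values.get(m.group(1), m.group(0)), template)
    missing = sorted(set(PLACEHOLDER.findall(filled)))
    return filled, missing


# Assumption: a shortened stand-in for the real message, with a made-up channel.
template = "Scope to #{{on-call channel}} and set a spend limit of {{amount}}."
text, missing = fill_message(template, {"on-call channel": "example-oncall"})
print(text)     # Scope to #example-oncall and set a spend limit of {{amount}}.
print(missing)  # ['amount']
```

Send the message once `missing` comes back empty.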

## Verifying it worked

From the on-call channel:

1. Ask `@Claude what can you access from this channel?` The list should
   match what the admin attached.
2. Ask `@Claude read ONCALL.md from {{repo}}`. If it can read the repo, the
   kit's Phase 4 gate passes and routines can be installed.

If either check fails, the access bundle is missing that piece. Send the
admin the specific gap, not the whole checklist again.
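
Finding the specific gap amounts to comparing what you requested with what
Claude reports. A minimal sketch, assuming you copy the connection names out
of Claude's reply by hand; `compare_access` and the tool names are
hypothetical.

```python
def compare_access(requested, reported):
    """Return (missing, unexpected), ignoring case and surrounding spaces."""
    wanted = {name.strip().lower() for name in requested}
    seen = {name.strip().lower() for name in reported}
    missing = sorted(wanted - seen)     # requested but not attached
    unexpected = sorted(seen - wanted)  # attached but never requested
    return missing, unexpected


# Assumption: placeholder names standing in for your real tools.
requested = ["example-metrics", "example-logs", "example-repo"]
reported = ["Example-Metrics", "example-repo"]
missing, unexpected = compare_access(requested, reported)
print(missing)     # ['example-logs']
print(unexpected)  # []
```

`missing` is what to send the admin. A non-empty `unexpected` also means the
lists don't match, so it's worth mentioning too.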

## Two gotchas worth knowing up front

- **DMs are different.** A DM with Claude runs on *your* claude.ai seat
  with your limits, not the channel's setup. Do on-call work in the
  channel, where the connections and audit trail live.
- **Access follows the channel, not the person.** What Claude can reach is
  decided by which channel you're in. If an access check fails in a thread,
  you're probably in a channel outside the bundle's scope. The same rule applies
  to the optional weather routine: the channel it posts to, and the
  Slack canvas holding its report page, must both be inside the bundle's
  scope.
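
Access to the bundle follows *where* the request happens: the channel, not
the person. A DM runs on *your* seat with your limits, not the channel's
setup. A rough mental model, not how Claude Tag is
implemented: the bundle dict, both functions, all names, and the treatment
of a canvas as a plain scope entry are assumptions.

```python
# Assumption: a channel-scoped bundle modeled as two sets (hypothetical names).
bundle = {
    "scope": {"#example-oncall", "#example-weather"},
    "connections": {"metrics", "logs", "code_host"},
}


def reachable_from(bundle, location):
    """Bundle connections usable at a location; there is no user argument."""
    if location in bundle["scope"]:
        return sorted(bundle["connections"])
    return []  # out-of-scope channels and DMs get nothing from the bundle


def weather_routine_gaps(bundle, channel, canvas):
    """Return whichever of the routine's two targets fall outside the scope."""
    return [target for target in (channel, canvas) if target not in bundle["scope"]]


print(reachable_from(bundle, "#example-oncall"))  # ['code_host', 'logs', 'metrics']
print(reachable_from(bundle, "dm"))               # []
print(weather_routine_gaps(bundle, "#example-weather", "example-canvas"))
# ['example-canvas']
```

The last call shows the easy miss: the posting channel is in scope, but the
canvas holding the report page is not.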
